---
title: Get a Model
url: https://platform.claude.com/docs/en/api/models/retrieve
---

# Get a Model

**GET** `/v1/models/{model_id}`

Get a specific model.

Use the response to look up information about a specific model or to resolve a model alias to a model ID.
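
Alias resolution can be sketched as a request followed by a read of the `id` field. This is a minimal sketch, assuming `curl` and `jq` are installed and `ANTHROPIC_API_KEY` is set; `resolve_model_id` is a hypothetical helper name, not part of the API.

```bash
# Hypothetical helper: print the model ID that an alias (or an ID) resolves to.
# Assumes curl and jq are installed and ANTHROPIC_API_KEY is set.
resolve_model_id() {
  local body
  # -f makes curl exit non-zero on an HTTP error status, so failures propagate.
  body=$(curl -fsS "https://api.anthropic.com/v1/models/$1" \
    -H 'anthropic-version: 2026-10-21' \
    -H "Authorization: Bearer $ANTHROPIC_API_KEY") || return 1
  printf '%s\n' "$body" | jq -r '.id'
}

# Usage: MODEL_ID=$(resolve_model_id "$MODEL_ALIAS")
```

Capturing the body before parsing it keeps a failed request from being hidden behind the exit status of `jq`.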

## Path parameters

- `model_id: string`

  Model identifier or alias.

## Headers

- `"anthropic-version": optional string`

  The version of the Claude API you want to use.

  For details, see [versioning and version history](https://platform.claude.com/docs/en/api/versioning?sdk=http).

- `"anthropic-workspace-id": optional string`

  Selects the Workspace for this request. The value is a Workspace ID (for example, `wrkspc_011CZkZaBF1tNoB5wlCeusgy`).

  Needed only for credentials that can act on more than one Workspace. A credential that belongs to a specific Workspace may omit the header; if the header is sent, it must match that Workspace.
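
One way to handle the optional Workspace header is to send it only when a Workspace ID is configured. This is a minimal sketch, assuming `curl` is installed and `ANTHROPIC_API_KEY` is set; the `get_model` function and the `WORKSPACE_ID` variable are hypothetical names.

```bash
# Hypothetical helper: fetch a model, adding the Workspace header only when needed.
# WORKSPACE_ID is an assumed variable name; leave it unset for a credential
# that belongs to a single Workspace.
get_model() {
  local model_id="$1"
  # Reuse the positional parameters as the list of curl header arguments.
  set -- -H 'anthropic-version: 2026-10-21' \
         -H "Authorization: Bearer $ANTHROPIC_API_KEY"
  if [ -n "${WORKSPACE_ID:-}" ]; then
    set -- "$@" -H "anthropic-workspace-id: $WORKSPACE_ID"
  fi
  curl -fsS "$@" "https://api.anthropic.com/v1/models/$model_id"
}

# Usage: WORKSPACE_ID=wrkspc_011CZkZaBF1tNoB5wlCeusgy get_model "$MODEL_ID"
```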

## Returns

- `ModelInfo object`

  - `type: "model"`

    Object type.

    For Models, this is always `"model"`.

    default: model

  - `id: string`

    Unique model identifier.

  - `capabilities: ModelCapabilities or null`

    Object mapping capability names to their support details. Keys are always present for all known capabilities.

    - `async_tools: CapabilitySupport`

      Whether the model accepts async tools: the `wait_20261101` tool, a `tool_result` whose `status` is `running`, and later results for the same tool call. When `supported` is false, a request that uses any of them gets a 400 from this model.

      - `supported: boolean`

        Whether this capability is supported by the model.

    - `batch: CapabilitySupport`

      Whether the model supports the Batch API.

    - `citations: CapabilitySupport`

      Whether the model supports citation generation.

    - `code_execution: CapabilitySupport`

      Whether code that the model runs in the code execution tool can call the request's other tools, as in programmatic tool calling and dynamic filtering for web search and web fetch. Support for the code execution tool itself is in `server_tools.code_execution`.

    - `context_management: ContextManagementCapability`

      Context management support and available strategies.

      - `clear_thinking_20251015: CapabilitySupport or null`

        Whether the `clear_thinking_20251015` strategy is supported.

      - `clear_tool_uses_20250919: CapabilitySupport or null`

        Whether the `clear_tool_uses_20250919` strategy is supported.

      - `compact_20260112: CapabilitySupport or null`

        Whether the `compact_20260112` strategy is supported.

      - `supported: boolean`

        Whether this capability is supported by the model.

    - `effort: EffortCapability`

      Effort (`reasoning_effort`) support and available levels.

      - `high: CapabilitySupport`

        Whether the model supports the `high` effort level.

      - `low: CapabilitySupport`

        Whether the model supports the `low` effort level.

      - `max: CapabilitySupport`

        Whether the model supports the `max` effort level.

      - `medium: CapabilitySupport`

        Whether the model supports the `medium` effort level.

      - `supported: boolean`

        Whether this capability is supported by the model.

      - `xhigh: CapabilitySupport or null`

        Whether the model supports the `xhigh` effort level.

    - `image_input: CapabilitySupport`

      Whether the model accepts image content blocks.

    - `pdf_input: CapabilitySupport`

      Whether the model accepts PDF content blocks.

    - `server_tools: ServerToolsCapability`

      Whether this model supports the web search and code execution server tools. `supported` is true when the model supports at least one of the tools. A supported tool can still be rejected for your organization, for example when an admin has turned web search off.

      - `code_execution: CapabilitySupport`

        Whether the model supports the code execution tool: true when the model supports at least one version of the tool, not necessarily every version.

      - `supported: boolean`

        Whether this capability is supported by the model.

      - `web_search: CapabilitySupport`

        Whether the model supports the web search tool: true when the model supports at least one version of the tool, not necessarily every version.

    - `structured_outputs: CapabilitySupport`

      Whether the model supports structured output (JSON mode and strict tool schemas).

    - `thinking: ThinkingCapability`

      Thinking capability and supported type configurations.

      - `supported: boolean`

        Whether this capability is supported by the model.

      - `types: ThinkingTypes`

        Supported thinking type configurations.

        - `adaptive: CapabilitySupport`

          Whether the model accepts thinking with type `adaptive` (the model decides whether and how much to think).

        - `between_tools: CapabilitySupport`

          Whether the model accepts thinking with type `between_tools` (thinking is turned off, and any short progress updates the model writes between tool calls come back as thinking blocks). `supported` is false exactly when a request that sends this type gets a 400 from this model. Even when `supported` is true, a request that sends `between_tools` can be rejected for another reason, such as an effort level the model does not allow with thinking off.

        - `disabled: CapabilitySupport`

          Whether the model accepts thinking with type `disabled` (thinking is turned off). `supported` is false exactly when a request that sends this type gets a 400 from this model, and true on a model that does not support thinking. Even when `supported` is true, a request that sends `disabled` can be rejected for another reason, such as an effort level the model does not allow with thinking off.

        - `enabled: CapabilitySupport`

          Whether the model accepts thinking with type `enabled` (extended thinking with a caller-set `budget_tokens`).

  - `created_at: string`

    RFC 3339 datetime string representing the time at which the model was released. May be set to an epoch value if the release date is unknown.

    format: date-time

  - `deprecated_at: string or null`

    RFC 3339 datetime string representing the time of the model's most recent deprecation. Populated for `deprecated` and `retired` models; `null` while the model is `active`.

    format: date-time

  - `display_name: string`

    A human-readable name for the model.

  - `lifecycle: "active" or "deprecated" or "retired"`

    The model's current lifecycle stage.

    - `active`: The model is available for use, open to new adopters, and not scheduled for retirement.
    - `deprecated`: The model remains callable for organizations with existing access, but is headed for retirement and closed to new adopters.
    - `retired`: The model is no longer available for use; inference requests naming it fail. It remains in the catalogue as the historical record of its retirement.

    default: active

    - `"active"`

    - `"deprecated"`

    - `"retired"`

  - `line: ModelLine or null`

    The model line this model belongs to, such as `opus` for both Claude Opus 4.5 and Claude Opus 4.6. More lines may be added. `null` when the model belongs to no line; do not infer a line from the `id`.

    - `"haiku"`

    - `"sonnet"`

    - `"opus"`

    - `"fable"`

    - `"mythos"`

  - `max_input_tokens: number or null`

    Maximum input context window size in tokens for this model.

  - `max_tokens: number or null`

    Maximum value for the `max_tokens` parameter when using this model.

  - `retires_at: string or null`

    RFC 3339 datetime string representing the model's currently scheduled retirement date. The schedule can be revised until retirement occurs; `null` while the model is `active` or while no retirement is scheduled. A past date on a `deprecated` model means retirement is overdue, not that it has occurred: `lifecycle` is the retirement signal.

    format: date-time
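
Because `lifecycle`, not `retires_at`, signals retirement, a client might branch on `lifecycle` and treat the date as informational. This is a minimal sketch, assuming `jq` is installed; `lifecycle_status` and its output labels are hypothetical.

```bash
# Hypothetical helper: read a ModelInfo object on stdin and print a status label.
# The labels are illustrative. Assumes jq is installed.
lifecycle_status() {
  jq -r '
    if .lifecycle == "active" then "ok"
    # A past retires_at means retirement is overdue, so the date is only reported.
    elif .lifecycle == "deprecated" then
      "migrate; retires_at=" + (.retires_at // "unscheduled")
    elif .lifecycle == "retired" then "unavailable"
    else "unknown"
    end'
}

# Usage, with model.json (assumed name) holding a saved response:
#   lifecycle_status < model.json
```

The function never compares `retires_at` with the current time, so a `deprecated` model whose date has passed is still reported as one to migrate away from rather than as unavailable.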

## Errors

Any method can also return the general [HTTP errors](https://platform.claude.com/docs/en/api/errors?sdk=http).

Each code below is the value of `error.details.error_code` in the response body.

- `claude_code_key_creator_not_member` (HTTP status 400)

  The API key belongs to the Claude Code workspace, and the user who created it is no longer a member of the organization or of that workspace.

- `organization_on_hold` (HTTP status 400)

  Anthropic has disabled the organization for trust and safety reasons. An organization disabled for any other reason, such as billing, does not get this code. `appeal_url`, when present, is where the organization can appeal.
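
Both codes share HTTP status 400, so telling them apart means reading `error.details.error_code`. This is a minimal sketch, assuming `jq` is installed; `explain_error` and its messages are hypothetical.

```bash
# Hypothetical helper: read an error response body on stdin and print a hint.
# Assumes jq is installed.
explain_error() {
  local body code
  body=$(cat)
  # "// empty" yields an empty string when the field is missing or null.
  code=$(printf '%s' "$body" | jq -r '.error.details.error_code // empty')
  case "$code" in
    claude_code_key_creator_not_member)
      echo "API key creator is no longer a member"
      ;;
    organization_on_hold)
      echo "organization on hold"
      ;;
    *)
      echo "other error"
      ;;
  esac
}

# Usage, with error.json (assumed name) holding a saved error body:
#   explain_error < error.json
```

When capturing the body with `curl`, omit `-f`, since that flag suppresses the response body on HTTP errors.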

## Example

```bash
curl "https://api.anthropic.com/v1/models/$MODEL_ID" \
    -H 'anthropic-version: 2026-10-21' \
    -H "Authorization: Bearer $ANTHROPIC_API_KEY"
```

### Response (200)

```json
{
  "id": "claude-opus-5-5",
  "capabilities": {
    "async_tools": {
      "supported": true
    },
    "batch": {
      "supported": true
    },
    "citations": {
      "supported": true
    },
    "code_execution": {
      "supported": true
    },
    "context_management": {
      "clear_thinking_20251015": {
        "supported": true
      },
      "clear_tool_uses_20250919": {
        "supported": true
      },
      "compact_20260112": {
        "supported": true
      },
      "supported": true
    },
    "effort": {
      "high": {
        "supported": true
      },
      "low": {
        "supported": true
      },
      "max": {
        "supported": true
      },
      "medium": {
        "supported": true
      },
      "supported": true,
      "xhigh": {
        "supported": true
      }
    },
    "image_input": {
      "supported": true
    },
    "pdf_input": {
      "supported": true
    },
    "server_tools": {
      "code_execution": {
        "supported": true
      },
      "supported": true,
      "web_search": {
        "supported": true
      }
    },
    "structured_outputs": {
      "supported": true
    },
    "thinking": {
      "supported": true,
      "types": {
        "adaptive": {
          "supported": true
        },
        "between_tools": {
          "supported": true
        },
        "disabled": {
          "supported": true
        },
        "enabled": {
          "supported": true
        }
      }
    }
  },
  "created_at": "2026-09-21T00:00:00Z",
  "deprecated_at": "2019-12-27T18:11:19.117Z",
  "display_name": "Claude Opus 5.5",
  "lifecycle": "active",
  "line": "opus",
  "max_input_tokens": 0,
  "max_tokens": 0,
  "retires_at": "2019-12-27T18:11:19.117Z",
  "type": "model"
}
```
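
Each capability in this response ends in a `supported` boolean, but `capabilities` itself and some entries (such as `effort.xhigh`) can be `null`. A minimal sketch of a null-safe check follows, assuming `jq` is installed; `supports` and its dotted-path argument are hypothetical conventions, not part of the API.

```bash
# Hypothetical helper: exit 0 if the ModelInfo object on stdin reports the
# capability at the given dotted path as supported. Assumes jq is installed.
supports() {
  # getpath returns null for missing or null entries, which compares unequal
  # to true; -e turns a false result into a non-zero exit status.
  jq -e --arg p "$1" \
    'getpath(["capabilities"] + ($p | split(".")) + ["supported"]) == true' \
    > /dev/null
}

# Usage, with model.json (assumed name) holding a saved response:
#   if supports server_tools.web_search < model.json; then echo "web search"; fi
```

Treating `null` as unsupported is a conservative choice. A positive result also does not guarantee acceptance: a supported server tool can still be rejected for your organization.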

## Example (Claude Platform on AWS)

```bash
curl "https://aws-external-anthropic.$AWS_REGION.api.aws/v1/models/$MODEL_ID" \
    -H 'anthropic-version: 2026-10-21' \
    --aws-sigv4 "aws:amz:$AWS_REGION:aws-external-anthropic" \
    --user "$AWS_ACCESS_KEY_ID:$AWS_SECRET_ACCESS_KEY" \
    -H "x-amz-security-token: $AWS_SESSION_TOKEN" \
    -H "anthropic-workspace-id: $ANTHROPIC_AWS_WORKSPACE_ID"
```

## Example (Google Cloud, Anthropic managed)

```bash
curl "https://claude.googleapis.com/v1/projects/$ANTHROPIC_GOOGLE_CLOUD_PROJECT/locations/global/workspaces/$ANTHROPIC_GOOGLE_CLOUD_WORKSPACE_ID/invoke/v1/models/$MODEL_ID" \
    -H 'anthropic-version: 2026-10-21' \
    -H "Authorization: Bearer $(gcloud auth application-default print-access-token)"
```