---
title: List Models
url: https://platform.claude.com/docs/en/api/models/list
---

# List Models

**GET** `/v1/models`

List available models.

Use the response to determine which models you can call through the API. More recently released models are listed first.
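
Because results are ordered newest first, the first match in `data` is the most recent one. A minimal sketch, assuming `jq` is installed; `newest_in_line` is a hypothetical helper name, not part of the API.

```bash
# Hypothetical helper (assumes jq is installed).
# Reads a List Models response on stdin and prints the ID of the first
# active model in the given line, or nothing if this page has no match.
newest_in_line() {
  jq -r --arg line "$1" \
    'first(.data[] | select(.line == $line and .lifecycle == "active") | .id)'
}

# Usage:
# curl -sS https://api.anthropic.com/v1/models \
#     -H 'anthropic-version: 2026-10-21' \
#     -H "Authorization: Bearer $ANTHROPIC_API_KEY" | newest_in_line opus
```

The sketch matches on the `line` field rather than parsing the `id`, and it inspects only the page it is given.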

## Query parameters

- `after_id: optional string`

  ID of the object to use as a cursor for pagination. When provided, returns the page of results immediately after this object.

- `before_id: optional string`

  ID of the object to use as a cursor for pagination. When provided, returns the page of results immediately before this object.

- `"lifecycle[]": optional array of "active" or "deprecated" or "retired"`

  Filter the list to models in any of the given lifecycle stages (`active`, `deprecated`, or `retired`). Up to 3 values. When omitted, the list contains the `active` and `deprecated` models; `retired` models appear only when `retired` is requested explicitly.

  maxItems: 3

  - `"active"`

  - `"deprecated"`

  - `"retired"`

- `limit: optional number`

  Number of items to return per page.

  Defaults to `20`. Ranges from `1` to `1000`.

  default: 20, minimum: 1, maximum: 1000
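
These parameters can be combined in one query string. A minimal sketch, assuming multiple lifecycle stages are sent by repeating the `lifecycle[]` key; `models_url` is a hypothetical helper name.

```bash
# Hypothetical helper: models_url LIMIT [STAGE...]
# Assumption: array values are sent by repeating the lifecycle[] key.
models_url() {
  local url="https://api.anthropic.com/v1/models?limit=$1"
  local stage
  shift
  for stage in "$@"; do
    case $stage in
      # %5B%5D is the percent-encoded form of [].
      active|deprecated|retired) url="$url&lifecycle%5B%5D=$stage" ;;
      *) echo "unknown lifecycle stage: $stage" >&2; return 1 ;;
    esac
  done
  printf '%s\n' "$url"
}

models_url 100 deprecated retired
# https://api.anthropic.com/v1/models?limit=100&lifecycle%5B%5D=deprecated&lifecycle%5B%5D=retired
```

Quote the result when passing it to `curl` (`curl "$(models_url 100 retired)" ...`) so the shell treats the URL as a single literal argument.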

## Headers

- `"anthropic-version": optional string`

  The version of the Claude API you want to use.

  See [versioning](https://platform.claude.com/docs/en/api/versioning?sdk=http) for details and the version history.

- `"anthropic-workspace-id": optional string`

  Optional header to select the Workspace for this request. The value is a Workspace ID (for example, `wrkspc_011CZkZaBF1tNoB5wlCeusgy`).

  Only needed for credentials that can act on more than one Workspace. A credential that belongs to a specific Workspace may omit it; if sent, it must match that Workspace.
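
A script that runs with either kind of credential can send the Workspace header only when one is configured. A minimal sketch; the `list_models` function and the `ANTHROPIC_WORKSPACE_ID` variable are hypothetical names chosen for illustration.

```bash
# Hypothetical wrapper. ANTHROPIC_WORKSPACE_ID is an assumed variable name.
list_models() {
  # Collect the curl header arguments in the positional parameters.
  set -- -H 'anthropic-version: 2026-10-21' \
         -H "Authorization: Bearer $ANTHROPIC_API_KEY"

  # Add the Workspace header only when an ID is set and non-empty.
  if [ -n "${ANTHROPIC_WORKSPACE_ID:-}" ]; then
    set -- "$@" -H "anthropic-workspace-id: $ANTHROPIC_WORKSPACE_ID"
  fi

  curl -sS https://api.anthropic.com/v1/models "$@"
}
```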

## Returns

- `data: array of ModelInfo`

  - `type: "model"`

    Object type.

    For Models, this is always `"model"`.

    default: model

  - `id: string`

    Unique model identifier.

  - `capabilities: ModelCapabilities or null`

    Object mapping capability names to their support details. Keys are always present for all known capabilities.

    - `async_tools: CapabilitySupport`

      Whether the model accepts async tools: the `wait_20261101` tool, a `tool_result` whose `status` is `running`, and later results for the same tool call. When `supported` is false, a request that uses any of them gets a 400 from this model.

      - `supported: boolean`

        Whether this capability is supported by the model.

    - `batch: CapabilitySupport`

      Whether the model supports the Batch API.

    - `citations: CapabilitySupport`

      Whether the model supports citation generation.

    - `code_execution: CapabilitySupport`

      Whether code that the model runs in the code execution tool can call the request's other tools, as in programmatic tool calling and dynamic filtering for web search and web fetch. Support for the code execution tool itself is in `server_tools.code_execution`.

    - `context_management: ContextManagementCapability`

      Context management support and available strategies.

      - `clear_thinking_20251015: CapabilitySupport or null`

        Whether the `clear_thinking_20251015` strategy is supported.

      - `clear_tool_uses_20250919: CapabilitySupport or null`

        Whether the `clear_tool_uses_20250919` strategy is supported.

      - `compact_20260112: CapabilitySupport or null`

        Whether the `compact_20260112` strategy is supported.

      - `supported: boolean`

        Whether this capability is supported by the model.

    - `effort: EffortCapability`

      Effort (`reasoning_effort`) support and available levels.

      - `high: CapabilitySupport`

        Whether the model supports the `high` effort level.

      - `low: CapabilitySupport`

        Whether the model supports the `low` effort level.

      - `max: CapabilitySupport`

        Whether the model supports the `max` effort level.

      - `medium: CapabilitySupport`

        Whether the model supports the `medium` effort level.

      - `supported: boolean`

        Whether this capability is supported by the model.

      - `xhigh: CapabilitySupport or null`

        Whether the model supports the `xhigh` effort level.

    - `image_input: CapabilitySupport`

      Whether the model accepts image content blocks.

    - `pdf_input: CapabilitySupport`

      Whether the model accepts PDF content blocks.

    - `server_tools: ServerToolsCapability`

      Whether this model supports the web search and code execution server tools. `supported` is true when the model supports at least one of the tools. A supported tool can still be rejected for your organization, for example when an admin has turned web search off.

      - `code_execution: CapabilitySupport`

        Whether the model supports the code execution tool: true when the model supports at least one version of the tool, not necessarily every version.

      - `supported: boolean`

        Whether this capability is supported by the model.

      - `web_search: CapabilitySupport`

        Whether the model supports the web search tool: true when the model supports at least one version of the tool, not necessarily every version.

    - `structured_outputs: CapabilitySupport`

      Whether the model supports structured output, JSON mode, and strict tool schemas.

    - `thinking: ThinkingCapability`

      Thinking capability and supported type configurations.

      - `supported: boolean`

        Whether this capability is supported by the model.

      - `types: ThinkingTypes`

        Supported thinking type configurations.

        - `adaptive: CapabilitySupport`

          Whether the model accepts thinking with type `adaptive` (the model decides whether and how much to think).

        - `between_tools: CapabilitySupport`

          Whether the model accepts thinking with type `between_tools` (thinking is turned off, and any short progress updates the model writes between tool calls are returned as thinking blocks). `supported` is false exactly when a request that sends this type gets a 400 from this model. A request that sends `between_tools` can still be rejected for another reason, such as an effort level the model does not allow with thinking off.

        - `disabled: CapabilitySupport`

          Whether the model accepts thinking with type `disabled` (thinking is turned off). `supported` is false exactly when a request that sends this type gets a 400 from this model, and true on a model that does not support thinking. A request that sends `disabled` can still be rejected for another reason, such as an effort level the model does not allow with thinking off.

        - `enabled: CapabilitySupport`

          Whether the model accepts thinking with type `enabled` (extended thinking with a caller-set `budget_tokens`).

  - `created_at: string`

    RFC 3339 datetime string representing the time at which the model was released. May be set to an epoch value if the release date is unknown.

    format: date-time

  - `deprecated_at: string or null`

    RFC 3339 datetime string representing the time of the model's most recent deprecation. Populated for `deprecated` and `retired` models; `null` while the model is `active`.

    format: date-time

  - `display_name: string`

    A human-readable name for the model.

  - `lifecycle: "active" or "deprecated" or "retired"`

    The model's current lifecycle stage.

    - `active`: The model is available for use, open to new adopters, and not scheduled for retirement.
    - `deprecated`: The model remains callable for organizations with existing access, but is headed for retirement and closed to new adopters.
    - `retired`: The model is no longer available for use; inference requests naming it fail. It remains in the catalog as the historical record of its retirement.

    default: active

    - `"active"`

    - `"deprecated"`

    - `"retired"`

  - `line: ModelLine or null`

    The model line this model belongs to, such as `opus` for both Claude Opus 4.5 and Claude Opus 4.6. More lines may be added. `null` when the model belongs to no line; do not infer a line from the `id`.

    - `"haiku"`

    - `"sonnet"`

    - `"opus"`

    - `"fable"`

    - `"mythos"`

  - `max_input_tokens: number or null`

    Maximum input context window size in tokens for this model.

  - `max_tokens: number or null`

    Maximum value for the `max_tokens` parameter when using this model.

  - `retires_at: string or null`

    RFC 3339 datetime string representing the model's currently scheduled retirement date. The schedule can be revised until retirement occurs; `null` while the model is `active` or while no retirement is scheduled. A past date on a `deprecated` model means retirement is overdue, not that it has occurred: `lifecycle` is the retirement signal.

    format: date-time

- `first_id: string or null`

  First ID in the `data` list. Can be used as the `before_id` for the previous page.

- `has_more: boolean`

  Whether there are more results in the requested page direction.

- `last_id: string or null`

  Last ID in the `data` list. Can be used as the `after_id` for the next page.
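
Together, `has_more` and `last_id` are enough to page forward through the full list. A minimal sketch, assuming `jq` is installed; `list_all_model_ids` is a hypothetical helper name.

```bash
# Hypothetical helper (assumes jq is installed).
# Prints every active and deprecated model ID, one per line, by following the after_id cursor.
list_all_model_ids() {
  local base='https://api.anthropic.com/v1/models?limit=1000'
  local url="$base"
  local page last_id
  while :; do
    # -f makes curl exit non-zero on an HTTP error, which stops the loop.
    page=$(curl -fsS "$url" \
        -H 'anthropic-version: 2026-10-21' \
        -H "Authorization: Bearer $ANTHROPIC_API_KEY") || return 1

    printf '%s' "$page" | jq -r '.data[].id'

    # Stop when there are no more results in this direction.
    [ "$(printf '%s' "$page" | jq -r '.has_more')" = true ] || break

    # last_id can be null; URL-encode it before reusing it as the cursor.
    last_id=$(printf '%s' "$page" | jq -r '.last_id // empty | @uri')
    [ -n "$last_id" ] || break
    url="$base&after_id=$last_id"
  done
}
```

Paging backward follows the same pattern with `first_id` passed as `before_id`.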

## Errors

Any method can also return the general [HTTP errors](https://platform.claude.com/docs/en/api/errors?sdk=http).

Each code below is the value of `error.details.error_code` in the response body.

- `claude_code_key_creator_not_member` (HTTP status 400)

  The API key belongs to the Claude Code workspace, and the user who created it is no longer a member of the organization or of that workspace.

- `organization_on_hold` (HTTP status 400)

  Anthropic has disabled the organization for trust and safety reasons. An organization disabled for any other reason, such as billing, does not get this code. `appeal_url`, when present, is where the organization can appeal.
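
Both codes share HTTP status 400, so a client has to read `error.details.error_code` to tell them apart. A minimal sketch, assuming `jq` is installed; `explain_models_error` is a hypothetical helper name.

```bash
# Hypothetical helper (assumes jq is installed).
# Reads an error response body on stdin and prints a short explanation.
explain_models_error() {
  local body code
  body=$(cat)
  code=$(printf '%s' "$body" | jq -r '.error.details.error_code // empty')
  case $code in
    claude_code_key_creator_not_member)
      echo "key creator is no longer a member of the organization or workspace"
      ;;
    organization_on_hold)
      echo "organization on hold"
      ;;
    *)
      echo "other error; see the general HTTP errors"
      ;;
  esac
}
```

Fetch the response without `curl -f` in this case, because that flag discards the error body the helper needs.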

## Example

```bash
curl https://api.anthropic.com/v1/models \
    -H 'anthropic-version: 2026-10-21' \
    -H "Authorization: Bearer $ANTHROPIC_API_KEY"
```

### Response (200)

```json
{
  "data": [
    {
      "id": "claude-opus-5-5",
      "capabilities": {
        "async_tools": {
          "supported": true
        },
        "batch": {
          "supported": true
        },
        "citations": {
          "supported": true
        },
        "code_execution": {
          "supported": true
        },
        "context_management": {
          "clear_thinking_20251015": {
            "supported": true
          },
          "clear_tool_uses_20250919": {
            "supported": true
          },
          "compact_20260112": {
            "supported": true
          },
          "supported": true
        },
        "effort": {
          "high": {
            "supported": true
          },
          "low": {
            "supported": true
          },
          "max": {
            "supported": true
          },
          "medium": {
            "supported": true
          },
          "supported": true,
          "xhigh": {
            "supported": true
          }
        },
        "image_input": {
          "supported": true
        },
        "pdf_input": {
          "supported": true
        },
        "server_tools": {
          "code_execution": {
            "supported": true
          },
          "supported": true,
          "web_search": {
            "supported": true
          }
        },
        "structured_outputs": {
          "supported": true
        },
        "thinking": {
          "supported": true,
          "types": {
            "adaptive": {
              "supported": true
            },
            "between_tools": {
              "supported": true
            },
            "disabled": {
              "supported": true
            },
            "enabled": {
              "supported": true
            }
          }
        }
      },
      "created_at": "2026-09-21T00:00:00Z",
      "deprecated_at": "2019-12-27T18:11:19.117Z",
      "display_name": "Claude Opus 5.5",
      "lifecycle": "active",
      "line": "opus",
      "max_input_tokens": 0,
      "max_tokens": 0,
      "retires_at": "2019-12-27T18:11:19.117Z",
      "type": "model"
    }
  ],
  "first_id": "first_id",
  "has_more": true,
  "last_id": "last_id"
}
```
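
A response of this shape can be filtered by capability or by lifecycle. A minimal sketch, assuming `jq` is installed and that `retires_at` is expressed in UTC; `models_supporting` and `overdue_models` are hypothetical helper names.

```bash
# Hypothetical helper (assumes jq is installed).
# Prints IDs of models where capabilities.<dotted path>.supported is true.
# A null or missing value anywhere on the path counts as unsupported.
models_supporting() {
  jq -r --arg path "$1" '
    .data[]
    | select((.capabilities | getpath($path | split("."))).supported == true)
    | .id'
}

# Hypothetical helper. Prints deprecated models whose scheduled retirement
# date has passed. Assumption: retires_at is in UTC, so comparing the first
# 19 characters as strings orders the timestamps correctly.
overdue_models() {
  jq -r --arg now "$(date -u +%Y-%m-%dT%H:%M:%S)" '
    .data[]
    | select(.lifecycle == "deprecated"
             and .retires_at != null
             and .retires_at[0:19] < $now)
    | .id'
}

# Usage, with the response saved to a hypothetical models.json:
# models_supporting thinking.types.adaptive < models.json
# overdue_models < models.json
```

`overdue_models` checks `lifecycle` first because a past `retires_at` alone does not mean the model has been retired.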

## Example (Claude Platform on AWS)

```bash
curl "https://aws-external-anthropic.$AWS_REGION.api.aws/v1/models" \
    -H 'anthropic-version: 2026-10-21' \
    --aws-sigv4 "aws:amz:$AWS_REGION:aws-external-anthropic" \
    --user "$AWS_ACCESS_KEY_ID:$AWS_SECRET_ACCESS_KEY" \
    -H "x-amz-security-token: $AWS_SESSION_TOKEN" \
    -H "anthropic-workspace-id: $ANTHROPIC_AWS_WORKSPACE_ID"
```

## Example (Google Cloud, Anthropic managed)

```bash
curl "https://claude.googleapis.com/v1/projects/$ANTHROPIC_GOOGLE_CLOUD_PROJECT/locations/global/workspaces/$ANTHROPIC_GOOGLE_CLOUD_WORKSPACE_ID/invoke/v1/models" \
    -H 'anthropic-version: 2026-10-21' \
    -H "Authorization: Bearer $(gcloud auth application-default print-access-token)"
```